# 00 — Feasibility report

**When:** before anything else. Read-only toward the repo under survey;
produces a report and a verdict. The single permitted write is creating or appending to
`migration/cost-log.tsv`.
**Prerequisites:** none. **Placeholders:** `[target language]`, `[kit path]`.

---

Read [kit path]/README.md, which defines the six-step process and the prompts
that run it. Open your report by restating the six steps, one line each.
Beyond that opening index, the README is your rubric, not your evidence: cite
it only to name the step you're applying, never to support a claim about this
repo. The case-study numbers it mentions are not estimates for this repo.
Don't run the other prompts yet.

Then read this codebase and tell me what a migration to [target language]
would look like. Deliver a report, not code. Read-only commands (grep, git
log, line counts) are fine; edits to the codebase under survey and test runs
are not. You get one build (plus the typecheck, if it's a separate command);
its timing is your baseline. Every claim gets a file path or a count you
actually gathered; everything else is labeled an assumption. Too big to read
fully? Sample, and say what you skipped.
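
A minimal sketch of evidence-gathering that stays inside those limits: file
and line counts per extension, a record of what was skipped, and a timer for
the one permitted build. The names `survey`, `time_once`, and `SKIP_DIRS` are
hypothetical, and the skip list is an assumption to adjust for this repo.

```python
import os
import subprocess
import time
from collections import Counter
from pathlib import Path

# Assumption: directories not worth counting. Adjust for the repo under survey.
SKIP_DIRS = {".git", "node_modules", "vendor", "build"}


def survey(root):
    """Count files and lines per extension; files are opened read-only."""
    files, lines, skipped = Counter(), Counter(), []
    for dirpath, dirnames, filenames in os.walk(root):
        for name in sorted(SKIP_DIRS.intersection(dirnames)):
            # Record the skip so the report can state it, then prune the walk.
            skipped.append(os.path.relpath(os.path.join(dirpath, name), root))
            dirnames.remove(name)
        for name in filenames:
            path = Path(dirpath, name)
            if not path.is_file():  # e.g. a broken symlink
                continue
            ext = path.suffix or "(none)"
            files[ext] += 1
            with path.open("rb") as handle:  # bytes: no decoding errors
                lines[ext] += sum(1 for _ in handle)
    return files, lines, skipped


def time_once(command, cwd):
    """Run one command; return (wall-clock seconds, exit code)."""
    start = time.perf_counter()
    result = subprocess.run(command, cwd=cwd)
    return time.perf_counter() - start, result.returncode
```

Report the exit code next to the timing: a build that fails early is not a
baseline.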

Start with the case for leaving: cite specific instances of pain in this code,
not the language's reputation.

Then make three calls for this repo, each ending in one committed line naming
the files that forced it — a call without file paths is no call:

1. **Structure-preserving or redesign?** Does this architecture translate
   one-to-one into idiomatic [target language], or does the move demand
   restructuring?
2. **What does verification cost?** Time the current build and typecheck as
   the baseline; state the scaling assumption behind your estimate for the
   target.
3. **Do the tests survive?** Count the tests that hit the public surface
   (they come with you) versus those that import internals (they die with the
   old language). Give three examples of each. This is a gate, not an
   observation: the migration has no exit condition without a judge that runs
   against both the old and new code through the public surface. If too little
   survives to be that judge, the verdict below must name "build the judge
   first" as a pre-Step-1 task (`prompts/00b-judge-setup.md`, run between this
   gate and Step 1) and sketch the parity scenarios you'd check against the
   old code. Those scenarios are the seed for that prompt.
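
One way to get the counts and examples for the third call without running a
test is to read import lines. This is a rough sketch, assuming imports start
with `import` or `from` and internals sit under a path segment named
`internal`; both patterns and the name `census` are hypothetical, so swap in
this repo's real conventions.

```python
import re

# Assumption: import statements begin with `import` or `from`.
IMPORT_LINE = re.compile(r"^[ \t]*(?:import|from)[ \t].*$", re.MULTILINE)
# Assumption (hypothetical): internals are marked by an `internal` segment.
INTERNAL = re.compile(r"\binternal\b")


def census(tests):
    """Split test files by what they import.

    `tests` maps a file path to its source text. Returns, per group, the
    file count and up to three example paths.
    """
    groups = {"public": [], "internal": []}
    for path, source in sorted(tests.items()):
        imports = IMPORT_LINE.findall(source)
        # A single internal import is enough to tie a file to the old code.
        uses_internals = any(INTERNAL.search(line) for line in imports)
        groups["internal" if uses_internals else "public"].append(path)
    return {name: (len(paths), paths[:3]) for name, paths in groups.items()}
```

This counts test files rather than test cases, and it misses internals reached
through helpers or fixtures, so open the examples before citing them.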

Then instantiate the six steps: what each concretely means in this repo, and
which of this kit's prompts runs it, with the blanks filled in from this
repo's paths and units of work. Where a step needs analysis you can't do
read-only, the filled-in prompt is the answer, not a guess. State each cost as
a visible multiplication (units of work × per-unit estimate) or as the word
unknown.
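
The rule as a small sketch: both factors stay visible, and a missing factor
yields `unknown` instead of a guess. The name `cost_line`, the choice of
minutes as the unit, and the sample numbers are assumptions for illustration.

```python
def cost_line(units, unit_name, minutes_per_unit):
    """Format a cost as a visible multiplication, or the word unknown."""
    if units is None or minutes_per_unit is None:
        return "unknown"
    # Assumption: the per-unit estimate is in minutes.
    total = units * minutes_per_unit
    return f"{units} {unit_name} × {minutes_per_unit} min = {total} min"


# Hypothetical inputs, not estimates for any repo.
print(cost_line(40, "files", 6))     # 40 files × 6 min = 240 min
print(cost_line(40, "files", None))  # unknown
```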

Then two sections the gate decision needs:

**Cost & duration.** A banded, order-of-magnitude token estimate for this
migration, derived from the repo you just surveyed. Bands only: a precise
number is forbidden, because it will be wrong and will erode trust. Show the
drivers explicitly: file count × review topology (implementer, two reviewers,
fixer per unit) × referee price. Then give estimated wall-clock and
active-attention minutes per step.

**Model plan.** Recommend a model tier per phase for this repo, with one line
of reasoning each. I make this decision at this gate; it is not a default. Tier by
blast radius: rulebook authorship and amendments → largest available model
(one-time work; every error replicates into every translated file); skeptic
reviewers → largest or mid tier, by gap complexity; high-volume translation
implementers → mid or small tier; fixers → mid tier (the compiler is the
real referee). Every post-feasibility prompt (01–06) takes my chosen models
as explicit `[model]` parameters.
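
The tiering guidance can be sketched as a table plus a self-check on a draft
plan. The phase keys and the name `check_plan` are hypothetical; the tiers
per phase come from the paragraph above.

```python
# Tiers by blast radius. The phase keys are hypothetical labels.
GUIDANCE = {
    "rulebook": {"largest"},
    "skeptic_reviewer": {"largest", "mid"},
    "implementer": {"mid", "small"},
    "fixer": {"mid"},
}


def check_plan(plan):
    """List the gaps in a plan that maps phase -> (tier, one-line reason)."""
    notes = []
    for phase, tiers in GUIDANCE.items():
        if phase not in plan:
            notes.append(f"{phase}: no recommendation")
            continue
        tier, reason = plan[phase]
        if tier not in tiers:
            notes.append(f"{phase}: {tier} departs from the guidance")
        if not reason.strip():
            notes.append(f"{phase}: missing reasoning")
    return notes
```

It returns notes instead of raising, because the final choice of models is
mine to make.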

End with a verdict: migrate now, later, or don't ("don't" is a valid outcome
of a fully sketched plan). Add the single fact that would change the verdict,
one this repo can't tell you, and how you'd check it in under a day. Close
with what you read and what you ran.

Append one timestamped line for this step to `migration/cost-log.tsv`. If the
file is absent, create it with the header
`step\ttimestamp\twall_clock_min\ttokens\tsubagents\tmodel` (each `\t` is a
literal tab). Use real values where available and `unknown` where not. Write
plain tab-separated values with no `key=` prefixes; a valid row looks exactly like:
`3	2026-06-11T14:02Z	21	2035336	35	claude-sonnet-4-6`
(your step number and values vary; the format doesn't).
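
A minimal sketch of that write, assuming a UTC timestamp at minute precision
as in the sample row. The name `append_cost_row` and its `now` parameter are
hypothetical; the column names are the ones in the header.

```python
from datetime import datetime, timezone
from pathlib import Path

HEADER = ("step", "timestamp", "wall_clock_min", "tokens", "subagents", "model")


def append_cost_row(path, step, wall_clock_min=None, tokens=None,
                    subagents=None, model=None, now=None):
    """Append one tab-separated row, writing the header first if needed."""
    path = Path(path)
    # Assumption: UTC, minute precision. `now` (hypothetical) overrides the clock.
    now = now or datetime.now(timezone.utc)
    values = (step, now.strftime("%Y-%m-%dT%H:%MZ"),
              wall_clock_min, tokens, subagents, model)
    is_new = not path.exists()
    path.parent.mkdir(parents=True, exist_ok=True)
    with path.open("a", encoding="utf-8", newline="\n") as log:
        if is_new:
            log.write("\t".join(HEADER) + "\n")
        # Test against None so a real 0 is logged as 0, not as unknown.
        cells = ("unknown" if value is None else str(value) for value in values)
        log.write("\t".join(cells) + "\n")
```

Append mode leaves existing rows untouched, and any value left out is logged
as `unknown`.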
