# 00b — Judge setup

**When:** after the feasibility gate signs off "migrate" and before Step 1, but
only when the feasibility report's call #3 found too few public-surface tests
to judge parity (the common case). If your existing suite already exercises the
public surface, or already lives in a third language (neither source nor
target), you have your judge: skip this prompt and carry that suite into Step 6.
**Prerequisites:** signed-off feasibility verdict; the call #3 test census
(which tests hit the public surface, which import internals).
**Placeholders:** `[target language]`, `[reviewer model]` (from the Model plan
signed off at the feasibility gate).

> Designed, not yet dogfooded — see RUN-NOTES. Runs 1–3 built their judge inside
> Step 6, which is exactly the late-judge failure this prompt exists to prevent
> (Run 1's referee shipped two comparator bugs before it could be trusted). Treat
> the output as a draft to debug, not a verdict to believe.

---

Use a workflow. The migration has no exit condition until a **judge** exists: a
single harness that evaluates the original code and the port on equal terms, so
"are we done?" has a mechanical answer instead of a feeling. The original code
is the executable spec; the judge is how you query it. Build it now, while the
old code still runs and nothing has been translated to bias you.

The judge must run against **both** implementations through the same external
interface — CLI, HTTP, file I/O, exported API — never through source-language
internals. A test that imports an internal function dies with the old language
and can't see the new code, so it can't judge anything. Three steps:

**1. Categorize.** Take the call #3 census and confirm it against the source:
classify every existing test as **portable** (expressible as an external call
that both implementations answer) or **internal-bound** (depends on functions,
private state, or language features that won't exist in [target language]).
Internal-bound tests are not judge material and stay behind, but note what
behavior each one guarded so it isn't lost. Report the two counts as a
grep/file receipt (the matches and file list behind each count), not a narrated
total.
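
A minimal sketch of a first-pass census that prints such a receipt, assuming the
old code is a Python package and its tests are `test_*.py` files. The names
`oldapp` and `oldapp.api`, and all three helpers, are hypothetical; swap in
whatever import scan fits the real source language.

```python
import ast
from pathlib import Path

# Assumption: hypothetical package name and its one exported module.
PACKAGE = "oldapp"
PUBLIC = "oldapp.api"


def is_internal(name):
    """True if a dotted name reaches into the package past its exported API."""
    parts = name.split(".")
    if parts[0] != PACKAGE:
        return False  # stdlib or third-party, not the code under migration
    if any(part.startswith("_") for part in parts):
        return True  # private by convention, even under the exported module
    return not (name == PUBLIC or name.startswith(PUBLIC + "."))


def internal_imports(source):
    """Return sorted (line, dotted name) pairs for each internal import."""
    hits = []
    for node in ast.walk(ast.parse(source)):
        if isinstance(node, ast.Import):
            names = [alias.name for alias in node.names]
        elif isinstance(node, ast.ImportFrom) and node.level == 0:
            names = [f"{node.module}.{alias.name}" for alias in node.names]
        else:
            continue  # not an import, or a relative import (not resolved here)
        hits.extend((node.lineno, name) for name in names if is_internal(name))
    return sorted(hits)


def census(test_dir):
    """Print a grep-style receipt and return (portable, internal_bound) paths."""
    portable, internal_bound = [], []
    for path in sorted(Path(test_dir).rglob("test_*.py")):
        hits = internal_imports(path.read_text(encoding="utf-8"))
        (internal_bound if hits else portable).append(path)
        for lineno, name in hits:
            print(f"{path}:{lineno}: internal import {name}")
        if not hits:
            print(f"{path}: no internal imports")
    print(f"portable={len(portable)} internal_bound={len(internal_bound)}")
    return portable, internal_bound
```

This works per file and sees only absolute imports, so it misses private state
reached through attributes, fixtures, or relative imports. Treat its "portable"
list as candidates to confirm test by test.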

**2. Rewrite for portability.** Convert the portable tests into assertions that
run against both old and new through the external interface: same inputs, same
expected outputs, diffed mechanically. Where the old code clearly has a behavior
that no test covers, write a real-world scenario instead; a handful of them,
diffed against the original, is enough. Then have two **adversarial
reviewers**, in separate contexts and on disjoint batches, check that no
rewrite weakened an assertion (a loosened tolerance, a dropped field, an
`assert truthy` where the original checked an exact value). Run them on
[reviewer model], per the Model plan; inheriting the session default is a
deviation, so log it. Every weakening they confirm against the original test is
a bug in the rewrite, not a reviewer error; fix the harness and resample.
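
A minimal sketch of the mechanical diff, assuming both implementations are CLIs
whose observable behavior is exit code, stdout, and stderr. `Scenario`,
`observe`, `diff_implementations`, and the 30-second timeout are hypothetical;
an HTTP or file I/O surface would need a different `observe`.

```python
import subprocess
from dataclasses import dataclass


@dataclass(frozen=True)
class Scenario:
    """Hypothetical shape for one external call: CLI arguments plus stdin."""

    name: str
    args: tuple = ()
    stdin: str = ""


def observe(command, scenario):
    """Run one implementation as a black box and record what a caller sees."""
    result = subprocess.run(
        [*command, *scenario.args],
        input=scenario.stdin,
        capture_output=True,
        text=True,
        timeout=30,  # assumption: tune to the slowest real scenario
    )
    return {
        "exit_code": result.returncode,
        "stdout": result.stdout,
        "stderr": result.stderr,
    }


def diff_implementations(old_command, new_command, scenarios):
    """Return (scenario, field, old value, new value) for every mismatch."""
    mismatches = []
    for scenario in scenarios:
        expected = observe(old_command, scenario)  # the original is the spec
        actual = observe(new_command, scenario)
        for field, value in expected.items():
            # Exact equality on every field: no tolerance, nothing dropped.
            if actual[field] != value:
                mismatches.append((scenario.name, field, value, actual[field]))
    return mismatches
```

Exact comparison is the safe default. Any normalization added later (stripped
whitespace, ignored stderr, masked timestamps) loosens every assertion at once,
so it belongs in front of the reviewers too.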

**3. Validate the judge against known answers.** A judge you haven't tested is a
guess. Run the full harness against the **original** code: it must pass clean.
Any failure here is a bug in the judge, because the original is the spec.
Then run it against **deliberately broken** original code: mutate a handful of
behaviors by hand (flip a comparison, drop an error path, change an output
format) and confirm the judge **fails** on each. A judge that doesn't catch
breakage isn't a judge; it's a green light wired to nothing. Report both runs:
N/N pass on the original, and one caught failure per injected mutation.
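
A minimal sketch of both validation runs, assuming hand-written mutations can be
applied as text substitutions. The toy program, its three cases, and the helper
names are hypothetical stand-ins for the real code and harness.

```python
import subprocess
import sys
import tempfile
from pathlib import Path

# Hypothetical stand-in for the original code: a tiny CLI.
ORIGINAL = """\
import sys
n = int(sys.argv[1])
if n < 0:
    sys.exit("error: negative")
print("size=" + ("big" if n >= 10 else "small"))
"""

# Hypothetical judge cases: (argument, expected exit code, expected stdout).
CASES = [("5", 0, "size=small\n"), ("10", 0, "size=big\n"), ("-1", 1, "")]

# One hand-written mutation per kind of breakage: (text to find, replacement).
MUTATIONS = {
    "flip a comparison": ("n >= 10", "n < 10"),
    "drop an error path": ("if n < 0:", "if False:"),
    "change an output format": ("size=", "size: "),
}


def failures(source):
    """Run every case against a candidate program; return the failing args."""
    failed = []
    with tempfile.TemporaryDirectory() as tmp:
        script = Path(tmp) / "candidate.py"
        script.write_text(source, encoding="utf-8")
        for arg, exit_code, stdout in CASES:
            result = subprocess.run(
                [sys.executable, str(script), arg],
                capture_output=True,
                text=True,
                timeout=30,
            )
            if (result.returncode, result.stdout) != (exit_code, stdout):
                failed.append(arg)
    return failed


def validate():
    """Require a clean pass on the original and a failure on every mutant."""
    broken = failures(ORIGINAL)
    if broken:
        raise RuntimeError(f"judge bug, original fails on: {broken}")
    print(f"original: {len(CASES)}/{len(CASES)} pass")

    caught = {}
    for name, (old, new) in MUTATIONS.items():
        # A substitution that matches nothing would leave the code unbroken.
        if ORIGINAL.count(old) != 1:
            raise ValueError(f"mutation must match exactly once: {name}")
        caught[name] = failures(ORIGINAL.replace(old, new))
        if not caught[name]:
            raise RuntimeError(f"judge missed mutation: {name}")
        print(f"caught '{name}' via {caught[name]}")
    return caught


if __name__ == "__main__":
    validate()
```

The expected values are fixed in `CASES` and each mutant is written to a
temporary copy, so a mutation can't leak into the baseline it is judged against.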

Stop and show me the harness, the portable/internal-bound counts, the reviewer
findings, and both validation runs — the clean pass and every caught mutation.
Nothing in Step 1 starts until I sign off that the judge is real. This harness
is the artifact Step 6 runs to call the migration done; keep it under version
control and keep it running until the end.

Append one timestamped line for this step to `migration/cost-log.tsv`. If the
file is absent, create it with the header
`step\ttimestamp\twall_clock_min\ttokens\tsubagents\tmodel`. Use real values
where available and `unknown` where not. Write plain tab-separated values with
no `key=` prefixes; a valid row looks exactly like:
`3	2026-06-11T14:02Z	21	2035336	35	claude-sonnet-4-6`
(your step number and values vary; the format doesn't).
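
One way to write that row, as a minimal sketch. The path, header, and row format
come from this prompt; the helper `append_cost_row`, its parameters, and reading
the timestamp as UTC at minute precision (inferred from the sample row) are
assumptions.

```python
from datetime import datetime, timezone
from pathlib import Path

HEADER = ("step", "timestamp", "wall_clock_min", "tokens", "subagents", "model")


def append_cost_row(
    step,
    wall_clock_min=None,
    tokens=None,
    subagents=None,
    model=None,
    path="migration/cost-log.tsv",
    now=None,
):
    """Hypothetical helper: append one row, writing the header if the file is new."""
    log = Path(path)
    log.parent.mkdir(parents=True, exist_ok=True)
    # Assumption: UTC at minute precision, matching the sample row.
    timestamp = (now or datetime.now(timezone.utc)).strftime("%Y-%m-%dT%H:%MZ")
    values = (step, timestamp, wall_clock_min, tokens, subagents, model)
    # Only missing values become "unknown"; a real 0 is kept.
    row = ["unknown" if value is None else str(value) for value in values]

    is_new = not log.exists()
    with log.open("a", encoding="utf-8", newline="\n") as handle:
        if is_new:
            handle.write("\t".join(HEADER) + "\n")
        handle.write("\t".join(row) + "\n")
```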
