# 01 — Dependency map

**When:** Step 1, can start immediately. **Prerequisites:** none (feeds the
work manifest and the rulebook's package map).
**Placeholders:** `[your dependency mechanism]`, `[crate / package / module]`,
`[reviewer model]` (from the Model plan signed off at the feasibility gate).
**Note:** this kit ships starter scripts — `scripts/depmap_python.py`,
`scripts/depmap_ts.mjs`, `scripts/depmap_c.py` — that implement the contract
below. Adapt one instead of writing from scratch.

---

Use a workflow. Before we migrate anything, build the **dependency map** — the
file that orders all the work, written for the agents that will read it.

Don't build it by having agents read files and report imports: you get a
different map every run, and you can't verify a nondeterministic artifact.
Write a deterministic script that parses [your dependency mechanism: imports,
include directives, build files] and emits one edge per line. Map in-repo
files only: a dependency on third-party, vendored, or generated code is not an
edge, and its absence from the map is not a miss. Trial the script on five
files and check its output by hand before running it on everything, and keep
it fast, because it will be re-run constantly. Commit the
script and write the map to a known path.
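
For shape only, here is a minimal sketch of such a script, assuming a Python
source tree whose import root is the repo root. It is not the kit's
`scripts/depmap_python.py`; the function names, the excluded directory names,
the demo files, and the tab-separated output are all assumptions.

```python
import ast
from pathlib import PurePosixPath

# Assumption: these directories hold third-party, vendored, or generated code.
EXCLUDED_DIRS = {"vendor", "third_party", "generated"}


def module_name(path):
    """Map a repo-relative path to its dotted module name."""
    parts = list(PurePosixPath(path).with_suffix("").parts)
    if parts[-1] == "__init__":
        parts.pop()
    return ".".join(parts)


def extract_edges(sources):
    """Hypothetical helper: {path: source text} -> sorted (file, dependency) pairs."""
    files = sorted(p for p in sources
                   if not EXCLUDED_DIRS & set(PurePosixPath(p).parts))
    index = {module_name(p): p for p in files}
    found = set()
    for path in files:
        package = list(PurePosixPath(path).parts[:-1])
        for node in ast.walk(ast.parse(sources[path])):
            if isinstance(node, ast.Import):
                names = [alias.name for alias in node.names]
            elif isinstance(node, ast.ImportFrom):
                # level 1 is the current package, level 2 its parent, and so on.
                base = package[:len(package) - node.level + 1] if node.level else []
                base = base + (node.module.split(".") if node.module else [])
                names = []
                for alias in node.names:
                    # "from pkg import x": x is either a submodule or a name in pkg.
                    sub = ".".join(base + [alias.name])
                    names.append(sub if sub in index else ".".join(base))
            else:
                continue
            for name in names:
                target = index.get(name)  # None: not in-repo, so not an edge
                if target and target != path:
                    found.add((path, target))
    return sorted(found)  # sorting makes the output identical on every run


# Hypothetical five-file trial input.
repo = {
    "app/__init__.py": "",
    "app/main.py": "import json\nfrom app import db\nimport vendor.lib\n",
    "app/db.py": "from .util import quote\n",
    "app/util.py": "",
    "vendor/lib.py": "",
}
for src, dst in extract_edges(repo):
    print(f"{src}\t{dst}")
```

This sketch sees only `import` statements, so dynamic loads such as
`importlib.import_module` calls produce no edge.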

From the graph, compute (in the script, not by judgment) the strongly
connected components and the **migration order**: topological, starting from
files with no in-repo dependencies and working upward. Every component bigger
than one file is a **cycle**; its files have no valid order among themselves,
so it migrates as a single batch. Then condense the graph to the target's
[crate / package / module] boundaries and check for cycles again: an acyclic
file graph does not imply an acyclic partition, and the partition is the
level the compiler enforces.
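
One way to get both results in a single pass is Tarjan's algorithm (my pick
for this sketch, not a requirement): with edges pointing from a file to its
dependency, it emits each component after everything that component depends
on. The function names and demo files are hypothetical, and treating the
top-level directory as the package is an assumption.

```python
def batches(nodes, edges):
    """Tarjan's SCC algorithm; returns components in dependency-first order."""
    deps = {n: set() for n in nodes}
    for src, dst in edges:
        deps[src].add(dst)
    index, low, stack, on_stack, out = {}, {}, [], set(), []

    def visit(v):
        index[v] = low[v] = len(index)
        stack.append(v)
        on_stack.add(v)
        for w in sorted(deps[v]):  # sorted traversal keeps the order stable
            if w not in index:
                visit(w)
                low[v] = min(low[v], low[w])
            elif w in on_stack:
                low[v] = min(low[v], index[w])
        if low[v] == index[v]:  # v is the root of a component: pop all of it
            component = []
            while True:
                w = stack.pop()
                on_stack.remove(w)
                component.append(w)
                if w == v:
                    break
            out.append(sorted(component))

    for v in sorted(deps):
        if v not in index:
            visit(v)
    return out


def condense(nodes, edges, package_of):
    """Collapse files to packages, dropping edges internal to a package."""
    pairs = {(package_of(s), package_of(d)) for s, d in edges}
    return {package_of(n) for n in nodes}, {(s, d) for s, d in pairs if s != d}


def top_dir(path):
    # Assumption: the top-level directory is the target package.
    return path.split("/")[0]


# Hypothetical graph: acyclic between files, cyclic between packages.
files = ["a/x.py", "a/z.py", "b/y.py"]
edges = [("a/x.py", "b/y.py"), ("b/y.py", "a/z.py")]
print(batches(files, edges))                      # [['a/z.py'], ['b/y.py'], ['a/x.py']]
print(batches(*condense(files, edges, top_dir)))  # [['a', 'b']]
```

The recursion is there for brevity; a long dependency chain can exceed
Python's recursion limit, so a large repo may need an iterative version.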

Then have two **skeptic reviewers** verify the map in parallel, with separate
contexts and disjoint samples. Run them on [reviewer model], per the Model
plan; inheriting the session default is a deviation, so log it. Each takes 20
files: 10 random, drawn from non-overlapping halves of the file list, and 10
adversarial, with the categories split between them. One reviewer takes the
largest and most macro-heavy files; the other takes platform-specific variants
and generated files (to confirm the script excludes the generated ones). For
each file, the reviewer lists its direct in-repo dependencies from the source
itself and returns rows with file:line evidence, not a verdict. Diff the rows
against the map in both directions: edges the script missed, and edges it
invented. Check each discrepancy against the source line before touching the
script; a discrepancy counts only if the source confirms it. Two contexts
double the cost, and that is deliberate: the dogfood map and
inventory catches came from adversarial review, not first drafts (RUN-NOTES).
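
A minimal sketch of the random draw and the two-way diff, assuming reviewer
rows come back as `(file, line, dependency)` tuples. That row shape, the
function names, the fixed seed, and the demo data are all assumptions.

```python
import random


def random_samples(files, exclude=(), k=10, seed=0):
    """Hypothetical helper: k files per reviewer, from non-overlapping halves.

    `exclude` holds adversarial picks and files used in earlier rounds.
    """
    pool = sorted(set(files) - set(exclude))
    mid = len(pool) // 2
    rng = random.Random(seed)  # seeded so the draw can be reproduced
    return [sorted(rng.sample(half, min(k, len(half))))
            for half in (pool[:mid], pool[mid:])]


def diff_rows(sample, rows, map_edges):
    """Return (missed, invented), limited to the files the reviewer read."""
    scoped = {(src, dst) for src, dst in map_edges if src in sample}
    claimed = {(src, dst) for src, _line, dst in rows}
    # Missed edges keep their file:line evidence for the source check.
    missed = sorted((f"{src}:{line}", dst) for src, line, dst in rows
                    if (src, dst) not in scoped)
    invented = sorted(scoped - claimed)
    return missed, invented


# Hypothetical data: one missed edge, one invented, one outside the sample.
rows = [("a.c", 3, "a.h"), ("a.c", 9, "log.h")]
map_edges = [("a.c", "a.h"), ("a.c", "old.h"), ("z.c", "a.h")]
missed, invented = diff_rows({"a.c"}, rows, map_edges)
print(missed)    # [('a.c:9', 'log.h')]
print(invented)  # [('a.c', 'old.h')]
```

Scoping the map to the sampled files matters: without it, every edge from an
unread file would show up as invented.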

Any confirmed discrepancy is a bug in the **script**, not the map. Fix the
script so it handles the pattern, not just the files that were caught, then
regenerate the whole map and resample with fresh reviewers and fresh files. A
round is clean only when both reviewers come back empty in both directions.
Stop after three failed rounds, or sooner if the same category keeps
recurring, and bring me the discrepancies themselves. Repeated failure usually
means the dependencies aren't statically discoverable, and what to do about
that is my decision, not another script
patch.
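
The stop rule can be sketched as a small decision function. It assumes each
round is recorded as the set of categories of its confirmed discrepancies
(both reviewers, both directions), and it reads "keeps recurring" as "appears
in two consecutive rounds". That reading, the function name, and the category
labels are assumptions.

```python
def next_action(rounds, max_failed=3):
    """Hypothetical helper: decide what follows the latest review round.

    `rounds` is oldest-first; every round before the last one failed,
    because a clean round ends the loop.
    """
    latest = rounds[-1]
    if not latest:
        return "clean"  # both reviewers empty in both directions
    if len(rounds) >= max_failed:
        return "escalate"  # out of rounds: report the discrepancies
    # Assumption: two rounds in a row counts as "keeps recurring".
    if len(rounds) >= 2 and latest & rounds[-2]:
        return "escalate"
    return "fix script, regenerate, resample"


print(next_action([{"macro include"}]))                     # fix script, regenerate, resample
print(next_action([{"macro include"}, {"macro include"}]))  # escalate
print(next_action([{"macro include"}, set()]))              # clean
```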

Closing action, once a round is clean: generate the work manifest from the
order with
`python3 scripts/make_manifest.py --order migration/depmap/order.txt --out migration/manifest.tsv --sub '<source prefix>=<target prefix>' --sub '<source ext>=<target ext>'`,
where the substitutions encode the rulebook's naming rules (§4). Report the
unit count from `wc -l`, not a narrated total.
Prompt 04's queue reads `migration/manifest.tsv`; this is where it comes
from.
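
To spot-check the manifest, it may help to compute a few expected target paths
independently. This sketch is not `make_manifest.py`'s logic: it assumes the
prefix rule applies only at the start of a path and the extension rule only at
the end, and the function name and the C-to-Rust values are hypothetical.

```python
def expected_target(path, prefix_sub, ext_sub):
    """Hypothetical helper: apply two 'old=new' rules to one source path."""
    old_prefix, new_prefix = prefix_sub.split("=", 1)
    old_ext, new_ext = ext_sub.split("=", 1)
    # Assumption: the prefix rule is anchored at the start of the path.
    if path.startswith(old_prefix):
        path = new_prefix + path[len(old_prefix):]
    # Assumption: the extension rule is anchored at the end of the path.
    if path.endswith(old_ext):
        path = path[:len(path) - len(old_ext)] + new_ext
    return path


print(expected_target("src/net/tcp.c", "src/=rust/src/", ".c=.rs"))    # rust/src/net/tcp.rs
print(expected_target("src/x.conf/io.c", "src/=rust/src/", ".c=.rs"))  # rust/src/x.conf/io.rs
```

The second path is the useful probe: an unanchored replace would also rewrite
the `.c` inside `x.conf`. If the manifest turns out to carry a header row,
`wc -l` counts that line too.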

Then stop and show me the counts, the cycle list at both granularities (file
and package), and the output file paths, not the whole map. Nothing downstream
gets built until I sign off. End the report with an estimated duration for the
next step (the gap inventory), in wall-clock and active-attention minutes,
derived from the counts you just gathered.

Append one timestamped line for this step to `migration/cost-log.tsv`. If the
file is absent, create it with the header
`step\ttimestamp\twall_clock_min\ttokens\tsubagents\tmodel`.
Use real values where available and `unknown` where not. Write plain
tab-separated values with no `key=` prefixes; a valid row looks exactly like:
`3	2026-06-11T14:02Z	21	2035336	35	claude-sonnet-4-6`
(your step number and values vary; the format doesn't).
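
A minimal sketch of that append. The header and row format come from above;
the function names are hypothetical, and converting the timestamp to UTC is
inferred from the `Z` suffix in the sample row.

```python
from datetime import datetime, timezone
from pathlib import Path

HEADER = "step\ttimestamp\twall_clock_min\ttokens\tsubagents\tmodel"


def format_row(step, when, wall_clock_min=None, tokens=None,
               subagents=None, model=None):
    """Hypothetical helper: one TSV row, with `unknown` for missing values."""
    # Assumption: minute-precision UTC, matching the sample row.
    stamp = when.astimezone(timezone.utc).strftime("%Y-%m-%dT%H:%MZ")
    values = [step, stamp, wall_clock_min, tokens, subagents, model]
    return "\t".join("unknown" if v is None else str(v) for v in values)


def append_row(path, row):
    """Hypothetical helper: write the header on first use, then append the row."""
    path = Path(path)
    path.parent.mkdir(parents=True, exist_ok=True)
    is_new = not path.exists()
    with path.open("a", encoding="utf-8", newline="\n") as log:
        if is_new:
            log.write(HEADER + "\n")
        log.write(row + "\n")


# Rebuilds the sample row without writing anything.
sample = format_row(3, datetime(2026, 6, 11, 14, 2, tzinfo=timezone.utc),
                    21, 2035336, 35, "claude-sonnet-4-6")
print(sample)
```

For this step, the call would be along the lines of
`append_row("migration/cost-log.tsv", format_row(1, datetime.now(timezone.utc)))`,
passing whichever real values are available.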
