# 02 — Gap inventory

**When:** Step 1, after a draft rulebook exists. **Prerequisites:** draft
RULEBOOK.md committed (the inventory records what its defaults won't cover).
**Placeholders:** `[name your gap]` is the thing the target language demands
that the source let you keep in your heads: ownership and lifetimes (→ Rust),
interface contracts, nullability (→ TypeScript strict), error propagation.
`[reviewer model]` comes from the Model plan signed off at the feasibility
gate.
**Template:** `templates/inventory.tsv` defines the columns.

---

Use a workflow. Before we migrate anything, build the **gap inventory**: one
flat table the implementers will grep before translating a file, not a
document anyone reads top to bottom. One row per site: file, symbol, source
construct, classification, the answer (target translation), the evidence, and
the status. The table captures whatever the target language demands that the
source let us keep in our heads: [name your gap]. A draft rulebook should
exist first; the inventory records what its defaults won't cover.
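
For the shape of a row, a minimal sketch, assuming snake_case column names in
the order listed; `templates/inventory.tsv` stays authoritative if it differs.
`InventoryRow`, the `CONFIRMED` status spelling, and every sample value (a
made-up C → Rust ownership site) are hypothetical.

```python
from dataclasses import astuple, dataclass, fields


@dataclass(frozen=True)
class InventoryRow:
    """Hypothetical row type: one site, one line of TSV."""

    # ASSUMPTION: names and order; templates/inventory.tsv overrides these.
    file: str
    symbol: str
    source_construct: str
    classification: str
    answer: str
    evidence: str
    status: str

    def to_tsv(self) -> str:
        values = astuple(self)
        # A tab or line break inside a field would shift columns or split the row.
        if any(ch in value for value in values for ch in "\t\r\n"):
            raise ValueError("fields must not contain tabs or line breaks")
        return "\t".join(values)


HEADER = "\t".join(field.name for field in fields(InventoryRow))

# Hypothetical sample values, not taken from any real run.
row = InventoryRow(
    file="src/buffer.c",
    symbol="buf_data",
    source_construct="char *",
    classification="borrowed",
    answer="&[u8]",
    evidence="src/buffer.c:41",
    status="CONFIRMED",
)
print(HEADER)
print(row.to_tsv())
```

Keeping each row on one physical line is what lets a single grep hit return
the whole answer, evidence included.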

Start with a sweep: enumerate every site where the gap appears, by grep and
script rather than judgment, and write the list to a file with a count. That
list is the definition of done: the inventory is complete when every site on
it has a row, and not before. Put the inventory at a fixed, committed path and
queue a rulebook rule that delegates these decisions to the inventory by path,
because the rulebook is how every implementer finds out the inventory exists.
I apply that rule with the first amendment batch; you never do.
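
A minimal sketch of the sweep and the done check, assuming one site per
matching line, identified as `path:line`. The function names, the
`# count:` header, the `sites.txt` filename, and the `malloc`/`free` pattern
are hypothetical; the real pattern depends on the gap being inventoried.

```python
import re
import tempfile
from pathlib import Path


def sweep(root: Path, glob: str, pattern: str) -> list[str]:
    """Return a sorted-by-file list of 'path:line' ids for every matching line."""
    regex = re.compile(pattern)
    sites = []
    for path in sorted(p for p in root.rglob(glob) if p.is_file()):
        text = path.read_text(encoding="utf-8", errors="replace")
        for lineno, line in enumerate(text.splitlines(), start=1):
            if regex.search(line):
                sites.append(f"{path.relative_to(root).as_posix()}:{lineno}")
    return sites


def write_site_list(sites: list[str], out: Path) -> None:
    # ASSUMPTION: the count goes on a leading comment line.
    body = "".join(f"{site}\n" for site in sites)
    out.write_text(f"# count: {len(sites)}\n{body}", encoding="utf-8")


def missing_sites(sites: list[str], covered: set[str]) -> list[str]:
    # ASSUMPTION: `covered` holds the site ids that already have a row.
    return [site for site in sites if site not in covered]


with tempfile.TemporaryDirectory() as tmp:
    root = Path(tmp)
    # Hypothetical source file: lines 1 and 3 touch ownership.
    (root / "a.c").write_text(
        "char *a = malloc(4);\nint n = 0;\nfree(a);\n", encoding="utf-8"
    )
    sites = sweep(root, "*.c", r"\b(malloc|free)\s*\(")
    write_site_list(sites, root / "sites.txt")
    listing = (root / "sites.txt").read_text(encoding="utf-8")

print(sites)                            # ['a.c:1', 'a.c:3']
print(missing_sites(sites, {"a.c:1"}))  # ['a.c:3']
```

Done means `missing_sites` comes back empty, which is a set comparison and
not an opinion.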

Then work the list, complex cases first. For each site, trace how the value
actually flows through the code and propose the answer, citing the call sites
that prove it: where it's created, where it changes, where it escapes. Then
two **skeptic reviewers** attack the entries, batched by file or struct. They
run in parallel, in separate contexts, neither seeing the other's verdict,
each required to cite the line that justifies its call. Run them on
[reviewer model], per the Model plan; inheriting the session default is a
deviation, so log it. Two reviewers per batch double the spend, but Run 1's
skeptic round caught seven evidence defects in twenty otherwise-confirmed rows
(RUN-NOTES). If a reviewer refutes an entry with evidence, revise once and
resubmit; if it is still contested, the row is UNKNOWN. No guessing: UNKNOWN
rows go into the table with the question I need answered. An UNKNOWN row still
gets a deterministic translation: the most conservative representation the
target language offers, plus a greppable TODO marker, so an implementer who
hits one ports it mechanically and the open question survives as a searchable
artifact, not a stalled batch.
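
The revise-once rule, as a minimal sketch of the control flow only. Plain
functions stand in for the reviewer agents and run one after the other here,
not in parallel. `Verdict`, `settle`, the `CONFIRMED` spelling, and treating
an uncited verdict as an error are all assumptions.

```python
from dataclasses import dataclass
from typing import Callable, Sequence


@dataclass(frozen=True)
class Verdict:
    """Hypothetical reviewer output."""

    refutes: bool
    cited_line: str


Reviewer = Callable[[str], Verdict]


def contested(answer: str, reviewers: Sequence[Reviewer]) -> bool:
    # Each reviewer receives only the answer, never another verdict.
    verdicts = [review(answer) for review in reviewers]
    # ASSUMPTION: a verdict without a citation is an error, not a vote.
    if any(not verdict.cited_line for verdict in verdicts):
        raise ValueError("every verdict must cite a line")
    return any(verdict.refutes for verdict in verdicts)


def settle(
    answer: str,
    reviewers: Sequence[Reviewer],
    revise: Callable[[str], str],
    fallback: str,
    question: str,
) -> tuple[str, str]:
    """Return (status, translation), allowing at most one revision."""
    if not contested(answer, reviewers):
        return "CONFIRMED", answer
    revised = revise(answer)
    if not contested(revised, reviewers):
        return "CONFIRMED", revised
    # Most conservative representation plus a greppable TODO marker.
    return "UNKNOWN", f"{fallback} /* TODO(port): {question} */"


# Hypothetical stubs: one reviewer always accepts, one refutes any borrow.
def lenient(answer: str) -> Verdict:
    return Verdict(refutes=False, cited_line="a.c:1")


def rejects_borrows(answer: str) -> Verdict:
    return Verdict(refutes=answer.startswith("&"), cited_line="a.c:3")


result = settle(
    "&[u8]",
    [lenient, rejects_borrows],
    revise=lambda _: "&mut [u8]",
    fallback="Vec<u8>",
    question="who frees this buffer?",
)
print(result)
```

One refuting reviewer is enough to contest a row, and there is no loop, so a
disagreement can cost at most two review rounds.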

Do the first 20 rows, then stop and show me before fanning out.

When you fan out, parallel agents never contend on one file; use the same
disk-state pattern as the translation queue. Each classifier writes its own
shard, `migration/inventory.<category>.tsv`, and the orchestrator merges them
at the end: dedupe on the (file, symbol, source_construct) key so a partial
write costs nothing on retry, sort deterministically, and report a mechanical
receipt, the `wc -l` output of the merged file, not a narrated total (Run 2's
narrated total didn't reconcile; the count is the audit). Progress invariant
while workers run: shard row counts must grow between polls. If a shard shows
no growth for three minutes, treat its worker as failed, recover its rows from
the journal or disk, and report the stall. Stalls are yours to heal, not mine
to notice.
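
A minimal sketch of the merge and the stall check, assuming headerless shards
with seven columns and the key in the first three, last row wins on a
duplicate key, and a merged file named `inventory.tsv`. Those choices, the
function names, and the sample rows are hypothetical.

```python
import tempfile
from pathlib import Path

COLUMNS = 7          # ASSUMPTION: column count; shards carry no header row.
STALL_SECONDS = 180  # Three minutes without growth.


def merge_shards(directory: Path, out: Path) -> int:
    """Dedupe and sort all shards into `out`; return its newline count."""
    rows: dict[tuple[str, ...], str] = {}
    for shard in sorted(directory.glob("inventory.*.tsv")):
        # Text after the final newline is an unfinished write, so drop it.
        for line in shard.read_text(encoding="utf-8").split("\n")[:-1]:
            cols = line.split("\t")
            if len(cols) != COLUMNS:
                raise ValueError(f"malformed row in {shard.name}: {line!r}")
            # ASSUMPTION: key is the first three columns; the last row wins.
            rows[tuple(cols[:3])] = line
    out.write_text("".join(f"{rows[k]}\n" for k in sorted(rows)), encoding="utf-8")
    # Re-read from disk and count newlines, which is what `wc -l` counts.
    return out.read_bytes().count(b"\n")


def find_stalled(
    last_growth: dict[str, tuple[int, float]], counts: dict[str, int], now: float
) -> list[str]:
    """Update `last_growth` in place; `counts` covers running workers only."""
    stalled = []
    for shard, count in counts.items():
        seen = last_growth.get(shard)
        if seen is None or count > seen[0]:
            last_growth[shard] = (count, now)
        elif now - seen[1] >= STALL_SECONDS:
            stalled.append(shard)
    return sorted(stalled)


with tempfile.TemporaryDirectory() as tmp:
    base = Path(tmp)
    # Hypothetical rows: one duplicate key and one truncated trailing write.
    row_a = "a.c\tf\tchar *\towned\tVec<u8>\ta.c:1\tCONFIRMED\n"
    row_b = "b.c\tg\tchar *\tborrowed\t&[u8]\tb.c:9\tCONFIRMED\n"
    (base / "inventory.one.tsv").write_text(row_b + row_b, encoding="utf-8")
    (base / "inventory.two.tsv").write_text(row_a + "c.c\th", encoding="utf-8")
    receipt = merge_shards(base, base / "inventory.tsv")
    merged = (base / "inventory.tsv").read_text(encoding="utf-8")

state: dict[str, tuple[int, float]] = {}
find_stalled(state, {"one": 1, "two": 1}, now=0)
stalled = find_stalled(state, {"one": 5, "two": 1}, now=180)
print(receipt, stalled)  # 2 ['two']
```

If the merged file carries a header row, `wc -l` reads one higher than the
number of rows; say so next to the receipt.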

When every site has a row, run the **joint audit**: adversarial agents read
the gap inventory and the **rulebook** together and hunt for contradictions,
such as a row the rules would translate wrong or a rule no row exercises. Each
conflict must name the rule, the row, and the concrete translation that goes
wrong: no contradiction without an example. Write each conflict into the file
with a proposed fix; apply confirmed fixes on the inventory side, but queue
rulebook changes for me and don't apply them. Then stop and show me the
counts, the UNKNOWN rows, and the conflict list. No implementer starts until I
sign off. End the report with an estimated duration for the next step (the
stress test) in wall-clock and active-attention minutes, derived from the row
counts you just produced.
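
The routing of audit conflicts can be sketched as follows, assuming each
conflict is a flat record that says which side its fix touches. `Conflict`,
its field names, the bucket names, holding unconfirmed inventory fixes back,
and the sample records are hypothetical.

```python
from dataclasses import dataclass


@dataclass(frozen=True)
class Conflict:
    """Hypothetical audit finding."""

    rule: str
    row: str
    bad_translation: str
    proposed_fix: str
    side: str  # ASSUMPTION: "inventory" or "rulebook".
    confirmed: bool


def route(conflict: Conflict) -> str:
    # No contradiction without an example: incomplete findings are rejected.
    required = (
        conflict.rule,
        conflict.row,
        conflict.bad_translation,
        conflict.proposed_fix,
    )
    if not all(required):
        return "reject"
    # Rulebook changes are queued for sign-off even when confirmed.
    if conflict.side == "rulebook":
        return "queue"
    if conflict.side != "inventory":
        raise ValueError(f"unknown side: {conflict.side!r}")
    # ASSUMPTION: unconfirmed inventory fixes are held, not applied.
    return "apply" if conflict.confirmed else "hold"


# Hypothetical findings, one per outcome.
findings = [
    Conflict("R4", "a.c/f", "&[u8] outlives buf", "use Vec<u8>", "inventory", True),
    Conflict("R4", "b.c/g", "double free", "narrow R4", "rulebook", True),
    Conflict("R7", "c.c/h", "clone in loop", "borrow", "inventory", False),
    Conflict("R9", "d.c/k", "", "unclear", "inventory", True),
]
routes = [route(finding) for finding in findings]
print(routes)  # ['apply', 'queue', 'hold', 'reject']
```
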
Append one timestamped line for this step to `migration/cost-log.tsv`. If the
file is absent, create it with the header
`step\ttimestamp\twall_clock_min\ttokens\tsubagents\tmodel` (each `\t` is a
tab character). Use real values where available, `unknown` where not. Plain
tab-separated values, no `key=` prefixes; a valid row looks exactly like:
`3	2026-06-11T14:02Z	21	2035336	35	claude-sonnet-4-6`
(your step number and values vary; the format doesn't).
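
A minimal sketch of the append, assuming the timestamp is UTC at minute
precision, as in the sample row. `append_cost_row` and its use of `None` for
an unavailable value are hypothetical; the usage writes to a temp directory
and reproduces the sample row.

```python
import tempfile
from datetime import datetime, timezone
from pathlib import Path

HEADER = ("step", "timestamp", "wall_clock_min", "tokens", "subagents", "model")


def append_cost_row(path, step, wall_clock_min=None, tokens=None,
                    subagents=None, model=None, now=None):
    """Hypothetical helper: append one row, writing the header on first use."""
    now = now or datetime.now(timezone.utc)
    # ASSUMPTION: UTC, minute precision, matching the sample row.
    stamp = now.astimezone(timezone.utc).strftime("%Y-%m-%dT%H:%MZ")
    values = (step, stamp, wall_clock_min, tokens, subagents, model)
    # ASSUMPTION: None marks a value that is not available.
    row = "\t".join("unknown" if value is None else str(value) for value in values)

    path.parent.mkdir(parents=True, exist_ok=True)
    is_new = not path.exists()
    with path.open("a", encoding="utf-8", newline="\n") as log:
        if is_new:
            log.write("\t".join(HEADER) + "\n")
        log.write(row + "\n")
    return row


with tempfile.TemporaryDirectory() as tmp:
    log_path = Path(tmp) / "migration" / "cost-log.tsv"
    when = datetime(2026, 6, 11, 14, 2, tzinfo=timezone.utc)
    append_cost_row(log_path, 3, 21, 2035336, 35, "claude-sonnet-4-6", now=when)
    append_cost_row(log_path, 4, wall_clock_min=0, now=when)
    lines = log_path.read_text(encoding="utf-8").splitlines()

print("\n".join(lines))
```

The `is None` test matters: a measured zero is a real value and must not be
logged as `unknown`.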
