# 05 — Survey build

**When:** Step 4, after the translation queue is empty. **SKIP ENTIRELY** if
Step 4 dissolved into Step 3 per the README, since your cheap referee already ran
in-loop. **Prerequisites:** Step 3 queue at zero (`queue_runner.mjs status`).
**Placeholders:** `[build command]`, `[module]` (your target's module
granularity), `[fixer model]`, `[reviewer model]` (from the Model plan
signed off at the feasibility gate).

---

Use a workflow. Run ONE scripted survey build: `[build command]` over
everything, once. Parse its diagnostics into a machine-readable queue: a TSV
with columns file, module, error code, and message, sliced by [module] and
ordered leaves-to-root per the dependency map. The error list is the queue;
nobody re-derives it by judgment.
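
A minimal sketch of that parse, to show that the queue can be derived with no
judgment calls. Assumptions, none of them fixed by this prompt: the
`build_queue` helper is hypothetical, diagnostics look like
`path:line:col: error[CODE]: message`, and the module is the second path
component (`src/<module>/...`). Adapt all three to your toolchain. The helper's
second argument is a list of module names, one per line, leaves first, that you
generate from the dependency map in `migration/depmap/`.

```shell
# Hypothetical helper. Usage: build_queue <build-output> <module-order>
# Prints TSV rows (file, module, error code, message), leaf modules first.
build_queue() (
  awk -v OFS='\t' '
    # First file: remember the topological rank of each module.
    FILENAME == ARGV[1] { rank[$1] = FNR; next }
    {
      # Assumed diagnostic shape: path:line:col: error[CODE]: message
      p = index($0, ": error[")
      if (p == 0) next
      rest = substr($0, p + 8)
      q = index(rest, "]: ")
      if (q == 0) next
      split($0, loc, ":")
      split(loc[1], part, "/")        # assumed layout: src/<module>/...
      msg = substr(rest, q + 3)
      gsub(/\t/, " ", msg)            # keep the row at four columns
      r = (part[2] in rank) ? rank[part[2]] : 999999   # unmapped modules last
      print r, loc[1], part[2], substr(rest, 1, q - 1), msg
    }
  ' "$2" "$1" | sort -t "$(printf '\t')" -k1,1n -k3,3 -k2,2 | cut -f2-
)
```

The rank column exists only to drive the sort and is cut before output, so the
result has exactly the four columns named above.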

Fan out fixers per module slice with **no compiler access**: they write
patches from the error text and the source alone. Fixers run on
[fixer model] and reviewers on [reviewer model], per the Model plan;
inheriting the session default is a deviation, so log it. Every fix gets
adversarial review under the same contract as Step 3: separate contexts, and
every finding cites a rule or a source line. The review doubles each slice's
cost; pay it anyway. Run 1 skipped the per-file review pass entirely, and the
exact failure class that pass catches survived to the compiler (RUN-NOTES,
Run 1 deviations). The daemon that owns the build is the only process that
reruns the survey build, once per round, to produce the next queue. Repeat
until the error count reaches zero.
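
One way to cut the queue into per-module slices for the fan-out, as a sketch.
The `slice_queue` name, the output directory, and the `NNN-module.tsv` naming
are assumptions; it also assumes the queue is already ordered leaves-to-root,
has the module in column 2, and that module names contain no `/`.

```shell
# Hypothetical helper. Usage: slice_queue <queue.tsv> <slice-dir>
# Writes one TSV per module and prints the number of slices.
slice_queue() (
  mkdir -p "$2" || exit 1
  rm -f "$2"/*.tsv                    # drop slices left from the previous round
  awk -F '\t' -v dir="$2" '
    # Number modules in first-seen order so filenames keep the queue order.
    !($2 in idx) { idx[$2] = ++n }
    {
      out = sprintf("%s/%03d-%s.tsv", dir, idx[$2], $2)   # assumed naming
      print >> out
      close(out)                      # avoid holding one handle per module
    }
    END { print n + 0 }
  ' "$1"
)
```

Each fixer receives one slice file plus the source. A count of 0 ends the loop
only if the build ran to completion; a build that crashed before emitting
diagnostics would also produce an empty queue.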

Transport: prefer `scripts/build_daemon.sh` as the referee. I start it once
(`./build_daemon.sh --cmd "[build command]"`), it reruns the build whenever
the tree changes, and each round's output lands in
`migration/build-output-rN.txt`. Fixers consume the numbered output files and
never run the compiler. Run 3 ran this step with the human relaying every
build by hand, which is fine for 2 rounds but not for 50. Zero-setup fallback:
I run `[build command] 2>&1 | tee migration/build-output-rN.txt` myself each
round, with the same files and the same contract.
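
For the manual fallback, a small wrapper can pick `N` so no round overwrites
an earlier one. This is a sketch, not what `build_daemon.sh` does: `run_round`
is a hypothetical name, and it assumes rounds are numbered from 1 with no gaps.

```shell
# Hypothetical helper. Usage: run_round <build command and its arguments>
run_round() (
  mkdir -p migration || exit 1
  # Assumed numbering: the first unused N, counting up from 1.
  n=1
  while [ -e "migration/build-output-r$n.txt" ]; do n=$((n + 1)); done
  out="migration/build-output-r$n.txt"
  # Merge stderr into stdout so diagnostics reach the file. A failing build
  # is the expected case here, so its exit status is deliberately ignored.
  { "$@" 2>&1 || true; } | tee "$out"
  echo "round $n written to $out" >&2
)
```

With a Make-based target, for example, `run_round make -k` keeps building
after the first failure, so one round surfaces more errors.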

Fixer post-write check: after writing a file, the output of
`grep -c 'TODO(port)' <file>` must equal the `todos=` value in its PORT STATUS
trailer. Recount mechanically; never report the number from memory. Run 3
shipped a trailer claiming `todos=1` where grep said 2; the grep is the
receipt, the trailer is the claim.
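
A minimal sketch of that check. The `check_todos` name is hypothetical, and it
assumes `todos=<number>` appears on or after the line containing
`PORT STATUS`; adjust the `sed` pattern if your trailer is laid out
differently.

```shell
# Hypothetical helper. Usage: check_todos <file>
# Succeeds only when the trailer claim matches the grep count.
check_todos() (
  # grep -c still prints 0 when nothing matches, but exits nonzero.
  actual=$(grep -c 'TODO(port)' "$1" || true)
  # Assumed trailer layout: last todos=<number> from PORT STATUS to end of file.
  claimed=$(sed -n '/PORT STATUS/,$ s/.*todos=\([0-9][0-9]*\).*/\1/p' "$1" | tail -n 1)
  if [ -n "$claimed" ] && [ "$actual" = "$claimed" ]; then
    echo "ok: $1 todos=$actual"
  else
    echo "MISMATCH: $1 trailer=${claimed:-missing} grep=$actual" >&2
    exit 1
  fi
)
```

`grep -c` counts matching lines, not occurrences: two markers on one line count
once, and a trailer that spells out `TODO(port)` would count itself.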

A recurring error pattern indicts the rulebook; it does not call for N
hand-fixes. Queue the rule amendment for me and propose regenerating the slice
that rule touched. Stop and show me the round-over-round error counts. End the
report with an estimated duration for the next step (Step 5: hello world, then
smoke) in wall-clock and active-attention minutes, based on the rounds you
just timed.
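
Both the round-over-round counts and the candidates for a rule amendment can
be computed mechanically. A sketch under assumptions: both function names are
hypothetical, error lines contain `: error[`, the queue has the file in
column 1 and the error code in column 3, and "recurring" is approximated as
one code appearing in at least a chosen number of distinct files (a shortlist
for review, not a verdict).

```shell
# Hypothetical helper: print "rN<TAB>error lines" for each round, from r1 up.
round_counts() (
  n=1
  while [ -e "migration/build-output-r$n.txt" ]; do
    # Assumed error marker; -F matches it as a literal string.
    count=$(grep -cF ': error[' "migration/build-output-r$n.txt" || true)
    printf 'r%s\t%s\n' "$n" "$count"
    n=$((n + 1))
  done
)

# Hypothetical helper. Usage: recurring_codes <queue.tsv> <min-files>
# Prints "file count<TAB>code" for codes seen in at least min-files files.
recurring_codes() {
  awk -F '\t' -v min="$2" '
    !seen[$3, $1]++ { files[$3]++ }   # count each (code, file) pair once
    END { for (c in files) if (files[c] >= min + 0) print files[c] "\t" c }
  ' "$1" | sort -k1,1nr -k2,2
}
```
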

Append one timestamped line for this step to `migration/cost-log.tsv`. If the
file is absent, create it with the header
`step\ttimestamp\twall_clock_min\ttokens\tsubagents\tmodel`. Record real
values where available and `unknown` where not. Use plain tab-separated
values with no `key=` prefixes; a valid row looks exactly like:
`3	2026-06-11T14:02Z	21	2035336	35	claude-sonnet-4-6`
(your step number and values vary; the format doesn't).
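
A minimal sketch of the append, assuming a hypothetical `log_cost` helper run
from the directory that holds `migration/`. The header, column order, and
timestamp shape follow the text above; the argument order is an assumption.

```shell
# Hypothetical helper.
# Usage: log_cost <step> <wall_clock_min> <tokens> <subagents> <model>
log_cost() (
  log=migration/cost-log.tsv
  mkdir -p migration || exit 1
  # Write the header only when the file does not exist yet.
  if [ ! -e "$log" ]; then
    printf 'step\ttimestamp\twall_clock_min\ttokens\tsubagents\tmodel\n' > "$log"
  fi
  # Empty or omitted values are recorded as "unknown"; the timestamp is UTC.
  printf '%s\t%s\t%s\t%s\t%s\t%s\n' \
    "$1" "$(date -u +%Y-%m-%dT%H:%MZ)" \
    "${2:-unknown}" "${3:-unknown}" "${4:-unknown}" "${5:-unknown}" >> "$log"
)
```

Pass an empty string for anything you could not measure, for example
`log_cost 4 "$minutes" "" "$subagents" "$model"` when the token count is
unavailable.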
