# 06 — Post-parity burndown

**When:** only after the Step 6 done-gate, meaning every parity test passes AND
the original suite re-runs clean on the original code, with both counts
documented (see README Step 6). Never run this alongside Step 6.
**Prerequisites:** Step 6 report with
both counts. **Placeholders:** `[target tree]`, `[reviewer model]` (from the
Model plan signed off at the feasibility gate).

---

Use a workflow. The port shipped bug-for-bug; everything it deferred is
recorded in its markers. Collect every `BUG(port)`, `TODO(port)`, and
`PERF(port)` marker from [target tree] by mechanical grep, not from memory,
and open the report with the count for each marker type as a receipt: the
grep output itself, not a narrated total.
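
A minimal sketch of the collection step, using a Python regex scan as a
stand-in for grep. The function names, the receipt layout, the skipped `.git`
directory, and the demo files are all assumptions for illustration.

```python
import re
import tempfile
from collections import Counter
from pathlib import Path

KINDS = ("BUG", "TODO", "PERF")
MARKER = re.compile(r"\b(BUG|TODO|PERF)\(port\)")


def collect_markers(root):
    """Hypothetical helper: one (kind, path, line_no, text) tuple per marker."""
    root = Path(root)
    hits = []
    for path in sorted(root.rglob("*")):
        rel = path.relative_to(root)
        # Assumption: version-control metadata is not part of the target tree.
        if not path.is_file() or ".git" in rel.parts:
            continue
        text = path.read_text(encoding="utf-8", errors="replace")
        for line_no, line in enumerate(text.split("\n"), start=1):
            # finditer counts two markers on one line as two markers.
            for match in MARKER.finditer(line):
                hits.append((match.group(1), rel.as_posix(), line_no, line.strip()))
    return hits


def receipt(hits):
    """Hypothetical layout: per-type counts, then path:line:text rows."""
    counts = Counter(kind for kind, *_ in hits)
    rows = [f"{kind}(port)\t{counts[kind]}" for kind in KINDS]
    rows += [f"{path}:{line_no}:{text}" for _, path, line_no, text in hits]
    return "\n".join(rows)


# Hypothetical two-file tree; the plain TODO must not be counted.
with tempfile.TemporaryDirectory() as tree:
    Path(tree, "a.src").write_text("// BUG(port): kept\nx\n// TODO(port): rename\n")
    Path(tree, "b.src").write_text("// PERF(port): copy\n// TODO: unrelated\n")
    hits = collect_markers(tree)

report = receipt(hits)
print(report)
```

Printing all three types, even at zero, keeps an empty category visible
instead of silently absent.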

Classify every marker as **fix now** or **document and close**, with one line
of reasoning per call. Document-and-close rows get their resolution written
next to the marker, and the marker is removed in one reviewed change.
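
"Every marker" is checkable. A rough sketch of reconciling the classification
table against the grep hits, assuming each marker is keyed by a `path:line`
string; `Row`, `check_classification`, and the sample rows are hypothetical.

```python
from collections import Counter
from dataclasses import dataclass

VERDICTS = {"fix now", "document and close"}


@dataclass(frozen=True)
class Row:
    """Hypothetical shape of one classification-table row."""
    location: str  # assumption: "path:line" as reported by grep
    verdict: str
    reason: str


def check_classification(grepped, rows):
    """Hypothetical helper: return problems; an empty list means it reconciles."""
    found = Counter(grepped)
    classified = Counter(row.location for row in rows)
    # Multiset differences catch skipped, duplicated, and invented rows.
    problems = [f"unclassified: {loc}" for loc in sorted((found - classified).elements())]
    problems += [f"extra row: {loc}" for loc in sorted((classified - found).elements())]
    for row in rows:
        if row.verdict not in VERDICTS:
            problems.append(f"bad verdict: {row.location}")
        # The reasoning must be present and fit on one line.
        if not row.reason.strip() or "\n" in row.reason:
            problems.append(f"needs one-line reason: {row.location}")
    return problems


# Hypothetical data: three grep hits, only two classified.
grepped = ["a.src:1", "a.src:3", "b.src:1"]
rows = [
    Row("a.src:1", "fix now", "wrong result is user-visible"),
    Row("a.src:3", "document and close", "cosmetic only"),
]
problems = check_classification(grepped, rows)
print(problems)  # ['unclassified: b.src:1']
```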

Every fix-now marker ships as its own flagged change: one marker, one change.
Each change re-runs the parity referee and proves the ONLY behavior that
changed is the marked defect; a fix that moves any other output is really two
changes, and it fails review. Reviewers run on [reviewer model], per the Model
plan; inheriting the session default is a deviation, so log it. A recurring
marker pattern is an indictment of the rulebook, same as ever: queue the
amendment for me.
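
One way the "only the marked defect moved" proof might look, assuming the
referee's results can be read as a test-id-to-output mapping before and after
the fix, and that each fix declares up front which tests it expects to move.
`review_fix` and the sample data are hypothetical, not the referee's interface.

```python
_MISSING = object()  # sentinel so an added or dropped test counts as a change


def review_fix(before, after, expected):
    """Hypothetical helper: return (collateral, unmoved) test-id lists.

    Assumption: before/after map test id -> captured output, and expected is
    the set of test ids covering the marked defect. Both lists empty = pass.
    """
    changed = {
        test_id
        for test_id in before.keys() | after.keys()
        if before.get(test_id, _MISSING) != after.get(test_id, _MISSING)
    }
    collateral = sorted(changed - expected)  # moved outside the marked defect
    unmoved = sorted(expected - changed)     # the fix had no visible effect here
    return collateral, unmoved


# Hypothetical run: the fix targets t2 but also moves t3, so review fails.
before = {"t1": "a", "t2": "b", "t3": "c"}
after = {"t1": "a", "t2": "B", "t3": "C"}
collateral, unmoved = review_fix(before, after, expected={"t2"})
print(collateral, unmoved)  # ['t3'] []
```

For a fix that should not alter output at all (a pure `PERF(port)` change, for
instance), `expected` is the empty set and any movement is collateral.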

Stop and show me the classification table and the per-fix parity results;
nothing merges until I sign off.

Append one timestamped line for this step to `migration/cost-log.tsv`. If the
file is absent, create it with the header
`step\ttimestamp\twall_clock_min\ttokens\tsubagents\tmodel` (each `\t` is a
literal tab). Use real values where available, `unknown` where not. Plain
tab-separated values, no `key=` prefixes; a valid row looks exactly like:
`3	2026-06-11T14:02Z	21	2035336	35	claude-sonnet-4-6`
(your step number and values vary; the format doesn't).
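
A minimal sketch of the append, assuming the timestamp is UTC at minute
precision as in the sample row. `append_cost_row` and its `now` parameter are
hypothetical, and the demo writes to a temporary directory.

```python
import tempfile
from datetime import datetime, timezone
from pathlib import Path

HEADER = ("step", "timestamp", "wall_clock_min", "tokens", "subagents", "model")


def append_cost_row(path, step, wall_clock_min=None, tokens=None,
                    subagents=None, model=None, now=None):
    """Hypothetical helper: append one TSV row, writing the header if absent."""
    path = Path(path)
    # Assumption: UTC, minute precision, matching the sample row.
    stamp = (now or datetime.now(timezone.utc)).astimezone(timezone.utc)
    values = (step, stamp.strftime("%Y-%m-%dT%H:%MZ"),
              wall_clock_min, tokens, subagents, model)
    cells = ["unknown" if value is None else str(value) for value in values]
    # An embedded tab or newline would shift columns or split the row.
    if any("\t" in cell or "\n" in cell for cell in cells):
        raise ValueError("cells must not contain tabs or newlines")
    path.parent.mkdir(parents=True, exist_ok=True)
    is_new = not path.exists()
    with path.open("a", encoding="utf-8", newline="\n") as log:
        if is_new:
            log.write("\t".join(HEADER) + "\n")
        log.write("\t".join(cells) + "\n")


# Reproduce the sample row, then add one row with no measurements available.
with tempfile.TemporaryDirectory() as tmp:
    target = Path(tmp, "migration", "cost-log.tsv")
    when = datetime(2026, 6, 11, 14, 2, tzinfo=timezone.utc)
    append_cost_row(target, 3, 21, 2035336, 35, "claude-sonnet-4-6", now=when)
    append_cost_row(target, 3, now=when)
    lines = target.read_text(encoding="utf-8").splitlines()

print("\n".join(lines))
```

The `is None` check matters: a real measurement of `0` is logged as `0`, not
as `unknown`.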
